# Sentry REST API — Endpoint Reference

All requests go to `${SENTRY_URL}/api/0/` with these headers:

```
Authorization: Bearer ${SENTRY_TOKEN}
Content-Type: application/json     # on any request with a body
```

Official docs: `https://docs.sentry.io/api/`.

Path conventions:
- `{org}` — organization **slug** (string, e.g. `acme`)
- `{project}` — project **slug** (string, e.g. `backend`)
- `{issue_id}` — issue **numeric ID**
- `{event_id}` — event's 32-hex-char ID

Most endpoints accept a trailing slash; a few require it.
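
A minimal sketch of these conventions, assuming Python's standard library. The helper name `build_request`, the host `sentry.example.com`, and the token value are hypothetical; only the `/api/0/` prefix, the two headers, and the trailing slash come from this reference.

```python
import json
import urllib.request
from urllib.parse import quote


def build_request(base_url, token, method, segments, body=None):
    """Hypothetical helper: build (but do not send) a Sentry API request."""
    # Percent-encode each segment so a value cannot add extra path levels.
    path = "/".join(quote(str(segment), safe="") for segment in segments)
    url = f"{base_url.rstrip('/')}/api/0/{path}/"  # always end with a slash
    headers = {"Authorization": f"Bearer {token}"}
    data = None
    if body is not None:
        # Content-Type is only set when the request carries a body.
        data = json.dumps(body).encode("utf-8")
        headers["Content-Type"] = "application/json"
    return urllib.request.Request(url, data=data, headers=headers, method=method)


# Hypothetical host and token; read SENTRY_URL / SENTRY_TOKEN in real use.
req = build_request("https://sentry.example.com", "placeholder-token",
                    "GET", ["projects", "acme", "backend"])
```

Passing the result to `urllib.request.urlopen` would send it.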

## Table of contents

- [Organizations](#organizations)
- [Projects](#projects)
- [Issues](#issues)
- [Events](#events)
- [Discover / events search](#discover--events-search)
- [Releases & deploys](#releases--deploys)
- [Stats](#stats)
- [Teams & members](#teams--members)
- [Alert rules](#alert-rules)
- [SDK keys & client config](#sdk-keys--client-config)
- [Cross-cutting notes](#cross-cutting-notes)

---

## Organizations

- **`GET /api/0/organizations/`** — Orgs the token can see.
- **`GET /api/0/organizations/{org}/`** — Org details.
- **`GET /api/0/organizations/{org}/projects/`** — Projects in org. Params: `cursor`, `query`.
- **`GET /api/0/organizations/{org}/repos/`** — Linked source repos (for commit/release linking).
- **`GET /api/0/organizations/{org}/environments/`** — Environments seen across the org.
- **`GET /api/0/organizations/{org}/tags/{key}/values/`** — Distinct values for a tag key org-wide.

## Projects

- **`GET /api/0/projects/`** — All projects the token can access (cross-org).
- **`GET/PUT/DELETE /api/0/projects/{org}/{project}/`** — One project. PUT body: `{"name","slug","platform","subjectPrefix","resolveAge"}` etc.
- **`GET/POST /api/0/projects/{org}/{project}/keys/`** — Client DSNs.
- **`GET /api/0/projects/{org}/{project}/environments/`** — Environments this project has reported.
- **`GET /api/0/projects/{org}/{project}/releases/`** — Releases scoped to the project.
- **`GET /api/0/projects/{org}/{project}/users/`** — Users seen in error events. Param: `query` (email/id/ip/username).
- **`GET /api/0/projects/{org}/{project}/stats/`** — Event counts over time. Params: `stat` (`received`/`rejected`/`blacklisted`), `since`, `until`, `resolution` (`10s`/`1h`/`1d`).
- **`GET /api/0/projects/{org}/{project}/filters/`** — Inbound data filters.
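
A sketch of a project `stats/` query, assuming `since` and `until` are Unix timestamps in seconds and the response is a list of `[timestamp, count]` pairs. Both helper names and the sample points are hypothetical.

```python
from datetime import datetime, timedelta, timezone
from urllib.parse import urlencode


def project_stats_path(org, project, until, hours, stat="received", resolution="1h"):
    """Hypothetical helper: path for the `hours` leading up to `until`."""
    since = until - timedelta(hours=hours)
    params = {
        "stat": stat,
        "since": int(since.timestamp()),  # assumption: Unix seconds
        "until": int(until.timestamp()),
        "resolution": resolution,
    }
    return f"/api/0/projects/{org}/{project}/stats/?{urlencode(params)}"


def total_events(points):
    """Sum the counts; assumes the response is [[timestamp, count], ...]."""
    return sum(count for _timestamp, count in points)


path = project_stats_path("acme", "backend",
                          datetime(2024, 1, 2, tzinfo=timezone.utc), hours=24)
total = total_events([[1704067200, 3], [1704070800, 5]])  # made-up points
```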

## Issues

Issue search has two entry points, org-wide and per-project, that share one query grammar.

- **`GET /api/0/organizations/{org}/issues/`** — Search across org. Params: `query`, `sort` (`date`/`new`/`freq`/`user`/`trends`/`inbox`/`recommended`), `statsPeriod` (e.g. `24h`, `14d`), `start`/`end` (ISO-8601, alternative to statsPeriod), `project` (numeric ID or slug, repeatable), `environment` (repeatable), `cursor`, `limit` (≤100), `shortIdLookup=1` to allow bare short IDs in `query`.
- **`GET /api/0/projects/{org}/{project}/issues/`** — Same, project-scoped.
- **`GET /api/0/organizations/{org}/issues/{issue_id}/`** — One issue. Includes `stats` (24h/30d series), `firstRelease`, `lastRelease`, `activity`, `userReportCount`.
- **`PUT /api/0/organizations/{org}/issues/{issue_id}/`** — Update. Body: `{"status":"resolved"|"resolvedInNextRelease"|"unresolved"|"ignored","statusDetails":{...},"assignedTo":"user@x"|"team:<team_id>","hasSeen":bool,"isBookmarked":bool,"isSubscribed":bool,"isPublic":bool}`. The numeric team id comes from `GET /api/0/organizations/{org}/teams/`.
- **`DELETE /api/0/organizations/{org}/issues/{issue_id}/`** — Delete (async).
- **`PUT/DELETE /api/0/organizations/{org}/issues/`** — Bulk. Pass `?id=1&id=2` or `?query=is:ignored` to select. With neither, it changes or deletes up to 1,000 unresolved issues; an empty `query=` matches resolved issues too. Same PUT body as single.
- **`GET /api/0/organizations/{org}/issues/{issue_id}/events/`** — Events in the group. Params: `query` (filter within the group), `environment`, `statsPeriod`, `cursor`, `per_page`, `full=true` (include stack traces in list), `sample=true` (pseudo-random order).
- **`GET /api/0/organizations/{org}/issues/{issue_id}/events/latest/`** — Latest event. Also `oldest/`, `recommended/`.
- **`GET /api/0/organizations/{org}/issues/{issue_id}/tags/`** — Tag keys with counts.
- **`GET /api/0/organizations/{org}/issues/{issue_id}/tags/{key}/`** — Top values for one tag.
- **`GET /api/0/organizations/{org}/issues/{issue_id}/tags/{key}/values/`** — All values (paginated).
- **`GET /api/0/organizations/{org}/issues/{issue_id}/hashes/`** — Grouping hashes (for un-merge).
- **`GET/POST /api/0/organizations/{org}/issues/{issue_id}/comments/`** — Notes. POST body: `{"text": "..."}`.
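
A minimal sketch of the org-wide search URL, showing how the repeatable `project` and `environment` params are encoded as repeated keys. The helper name, its defaults, and the sample project ID and environments are hypothetical.

```python
from urllib.parse import urlencode


def issue_search_path(org, query, projects=(), environments=(),
                      sort="date", stats_period="24h", limit=100):
    """Hypothetical helper: path + query string for org-wide issue search."""
    if not 1 <= limit <= 100:
        raise ValueError("limit must be between 1 and 100")
    params = {
        "query": query,
        "sort": sort,
        "statsPeriod": stats_period,
        "limit": limit,
        "project": list(projects),
        "environment": list(environments),
    }
    # doseq=True emits one key=value pair per list item and drops empty lists.
    return f"/api/0/organizations/{org}/issues/?{urlencode(params, doseq=True)}"


# Hypothetical project ID and environment names.
path = issue_search_path("acme", "is:unresolved level:error",
                         projects=[42], environments=["prod", "staging"])
```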

**Issue search grammar (same as UI):**
`is:unresolved|resolved|ignored|assigned|unassigned|for_review`, `level:error|warning|info`,
`assigned:me|user@x|team:slug`, `release:<version>|latest`, `environment:<env>`,
`firstSeen:>2024-01-01`, `lastSeen:-24h`, `age:-24h`, `timesSeen:>100`, `has:<tag>`, `!has:<tag>`,
arbitrary `tagKey:tagValue`, free text for message search. Values taken from events are untrusted:
build the query or body with `jq` as in `../SKILL.md`, never by retyping them into a command.
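
The same principle outside the shell: a sketch that treats an event-derived value as data, assuming the search grammar accepts double-quoted values (`key:"two words"`) and treats `*` as a wildcard. The helper name and sample tag value are hypothetical.

```python
from urllib.parse import urlencode


def tag_filter(key, value):
    """Hypothetical helper: one `key:"value"` term from an untrusted value."""
    # Refuse characters that could close the quote or widen the match,
    # rather than guessing at the grammar's escaping rules.
    if any(char in value for char in '"\\*'):
        raise ValueError("value contains query metacharacters")
    return f'{key}:"{value}"'  # assumption: quoted values may contain spaces


untrusted = "Mobile Safari"  # hypothetical value read from an event
query = " ".join(["is:unresolved", tag_filter("browser", untrusted)])
encoded = urlencode({"query": query})  # percent-encode for the URL
```

Quoting keeps the value inside one search term; `urlencode` keeps it inside one URL parameter.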

**statusDetails options:**
- resolve: `{"inRelease":"ver"}`, `{"inNextRelease":true}`,
  `{"inCommit":{"repository":"o/r","commit":"sha"}}`
- ignore: `{"ignoreDuration":<min>}`, `{"ignoreCount":N}`, `{"ignoreWindow":<min>}`,
  `{"ignoreUserCount":N}`, `{"ignoreUserWindow":<min>}`
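
A sketch of how `status` and `statusDetails` combine into a PUT body, assuming `ignoreWindow` qualifies `ignoreCount` (N events within the window). The helper names, repository, and commit value are hypothetical.

```python
import json


def resolve_in_commit(repository, commit):
    """Hypothetical helper: resolve the issue as fixed by a commit."""
    return {
        "status": "resolved",
        "statusDetails": {"inCommit": {"repository": repository, "commit": commit}},
    }


def ignore_until_count(count, window_minutes=None):
    """Hypothetical helper: ignore the issue until it recurs `count` times."""
    details = {"ignoreCount": count}
    if window_minutes is not None:
        # Assumption: the window limits the count to this many minutes.
        details["ignoreWindow"] = window_minutes
    return {"status": "ignored", "statusDetails": details}


resolve_body = resolve_in_commit("acme/backend", "abc123")  # placeholder values
payload = json.dumps(ignore_until_count(100, window_minutes=60))
```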

## Events

- **`GET /api/0/projects/{org}/{project}/events/`** — Raw event stream. Param: `full=true`.
- **`GET /api/0/projects/{org}/{project}/events/{event_id}/`** — One event, full payload including `entries[]` (exception, breadcrumbs, request, threads), `tags`, `contexts`, `sdk`.
- **`GET /api/0/organizations/{org}/eventids/{event_id}/`** — Resolve an event ID to its project + issue.

Event `entries[]` is a list of typed sections. The exception section:
```json
{"type": "exception", "data": {"values": [
  {"type": "ValueError", "value": "...", "module": "...",
   "stacktrace": {"frames": [{"filename","function","lineNo","colNo","context","vars","inApp"}, ...]}}
]}}
```
Frames are ordered **outermost → innermost** (the crash site is `frames[-1]`).
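
A minimal sketch of locating the crash site, assuming chained exceptions in `values[]` are ordered oldest to newest and that `stacktrace` may be null. The helper name and the sample event are hypothetical.

```python
def crash_frame(event, in_app_only=False):
    """Hypothetical helper: innermost frame of the last exception, or None."""
    for entry in event.get("entries", []):
        if entry.get("type") != "exception":
            continue
        values = entry["data"].get("values") or []
        if not values:
            return None
        # Assumption: the most recent chained exception is last.
        stacktrace = values[-1].get("stacktrace") or {}
        frames = stacktrace.get("frames") or []
        if in_app_only:
            frames = [frame for frame in frames if frame.get("inApp")]
        return frames[-1] if frames else None
    return None


# Made-up event: application code calls into a library, which raises.
event = {"entries": [{"type": "exception", "data": {"values": [{
    "type": "ValueError",
    "stacktrace": {"frames": [
        {"function": "handler", "lineNo": 10, "inApp": True},
        {"function": "parse", "lineNo": 88, "inApp": False},
    ]},
}]}}]}
```

The literal crash site is often library code, so `in_app_only=True` tends to be the more useful view for triage.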

## Discover / events search

Cross-project, column-selectable event queries (the "Discover" / "Explore" feature in the UI).

- **`GET /api/0/organizations/{org}/events/`** — Params: `field` (repeatable, e.g. `title`, `count()`, `p95(transaction.duration)`), `query`, `sort`, `per_page`, `statsPeriod` or `start`/`end`, `project`, `environment`, `dataset` (`errors`/`logs`/`profile_functions`/`spans`/`tracemetrics`/`uptime_results`; `transactions`/`discover` are legacy).
- **`GET /api/0/organizations/{org}/events-stats/`** — Time-series. Params as above plus `interval`, `yAxis` (repeatable aggregate).
- **`GET /api/0/organizations/{org}/events-meta/`** — Count matching events (`{"count": N}`).
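
A sketch of a "top error titles by count" query against `events/`, assuming a leading `-` in `sort` means descending and that the sort key has to be one of the selected fields. The helper name and its defaults are hypothetical.

```python
from urllib.parse import urlencode


def discover_path(org, fields, query="", sort=None, dataset="errors",
                  stats_period="24h", per_page=10):
    """Hypothetical helper: path + query string for a Discover query."""
    params = [("field", field) for field in fields]  # `field` is repeatable
    params += [("query", query), ("dataset", dataset),
               ("statsPeriod", stats_period), ("per_page", per_page)]
    if sort is not None:
        # Assumption: "-" prefix sorts descending; key must be a selected field.
        if sort.lstrip("-") not in fields:
            raise ValueError("sort key must be one of the selected fields")
        params.append(("sort", sort))
    return f"/api/0/organizations/{org}/events/?{urlencode(params)}"


path = discover_path("acme", ["title", "count()"],
                     query="level:error", sort="-count()")
```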

## Releases & deploys

- **`GET /api/0/organizations/{org}/releases/`** — Params: `query`, `per_page`, `cursor`, `project`.
- **`POST /api/0/organizations/{org}/releases/`** — Body: `{"version","projects":["slug"],"refs":[{"repository","commit","previousCommit"}],"dateReleased"}`.
- **`GET/PUT/DELETE /api/0/organizations/{org}/releases/{version}/`** — One release.
- **`GET /api/0/organizations/{org}/releases/{version}/commits/`** — Commits in the release. There is no POST on this path; attach commits via the `commits` / `refs` arrays on the release create/update body.
- **`GET /api/0/organizations/{org}/releases/{version}/commitfiles/`** — Changed files.
- **`GET/POST /api/0/organizations/{org}/releases/{version}/deploys/`** — Deploys. POST body: `{"environment","name","url","dateStarted","dateFinished"}`.
- **`GET/POST /api/0/organizations/{org}/releases/{version}/files/`** — Source maps / debug files. POST is `multipart/form-data`.
- **`GET /api/0/organizations/{org}/sessions/`** — Release health (crash-free rate). Params: `field` (e.g. `sum(session)`, `crash_free_rate(session)`), `groupBy`, `interval`, `statsPeriod`.
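
A sketch of the create-release-then-record-deploy sequence as `(method, path, body)` tuples. The helper name, version string, repository, commit, and environment are hypothetical; it assumes the fields it omits are optional.

```python
from urllib.parse import quote


def release_and_deploy(org, project, version, repository, commit, environment):
    """Hypothetical helper: the two POSTs, in the order they should be sent."""
    base = f"/api/0/organizations/{org}/releases/"
    release_body = {
        "version": version,  # raw string in the JSON body
        "projects": [project],
        # Commits are attached through `refs`, not a POST to commits/.
        "refs": [{"repository": repository, "commit": commit}],
    }
    # The version is percent-encoded only where it appears in the path.
    deploy_path = f"{base}{quote(version, safe='')}/deploys/"
    return [
        ("POST", base, release_body),
        ("POST", deploy_path, {"environment": environment}),
    ]


calls = release_and_deploy("acme", "backend", "backend@1.2.0+build.5",
                           "acme/backend", "abc123", "prod")  # placeholders
```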

## Stats

- **`GET /api/0/organizations/{org}/stats_v2/`** — Params: `statsPeriod` or `start`/`end`, `interval` (`1h`/`1d`), `groupBy` (**required**, repeatable: `project`/`outcome`/`reason`/`category`), `field` (**required**: `sum(quantity)`/`sum(times_seen)`), `category` (`error`/`transaction`/`attachment`/`replay`/`profile`/`monitor`), `project`, `outcome`.
- **`GET /api/0/projects/{org}/{project}/stats/`** — Legacy project event counts.
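
A minimal sketch of a `stats_v2/` query that checks the two required params before sending. The helper name and its defaults are hypothetical; the allowed values are the ones listed above.

```python
from urllib.parse import urlencode

GROUP_BY = {"project", "outcome", "reason", "category"}
FIELDS = {"sum(quantity)", "sum(times_seen)"}


def stats_v2_path(org, group_by, field, category="error",
                  stats_period="14d", interval="1d"):
    """Hypothetical helper: validate required params, then build the path."""
    if not group_by or not set(group_by) <= GROUP_BY:
        raise ValueError(f"groupBy must be a non-empty subset of {GROUP_BY}")
    if field not in FIELDS:
        raise ValueError(f"field must be one of {FIELDS}")
    params = {"groupBy": list(group_by), "field": field, "category": category,
              "statsPeriod": stats_period, "interval": interval}
    # doseq=True repeats groupBy once per item.
    return f"/api/0/organizations/{org}/stats_v2/?{urlencode(params, doseq=True)}"


# Error volume per project, split by outcome.
path = stats_v2_path("acme", ["project", "outcome"], "sum(quantity)")
```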

## Teams & members

- **`GET/POST /api/0/organizations/{org}/teams/`** — Teams. POST body: `{"name","slug"}`.
- **`GET/PUT/DELETE /api/0/teams/{org}/{team}/`** — One team.
- **`GET /api/0/teams/{org}/{team}/members/`** — Team membership.
- **`GET/POST /api/0/teams/{org}/{team}/projects/`** — Projects assigned to the team.
- **`GET /api/0/organizations/{org}/members/`** — Org members with roles.
- **`GET /api/0/organizations/{org}/users/`** — Members with linked team info.

## Alert rules

Two types: **issue alerts** (rule-based, per project) and **metric alerts** (threshold on an
aggregate, org-scoped).

- **`GET/POST /api/0/projects/{org}/{project}/rules/`** — Issue alert rules. Body has `conditions[]`, `filters[]`, `actions[]`, `frequency`, `actionMatch`.
- **`GET/PUT/DELETE /api/0/projects/{org}/{project}/rules/{rule_id}/`** — One issue alert rule.
- **`GET/POST /api/0/organizations/{org}/alert-rules/`** — Metric alert rules. Body: `{"name","dataset","query","aggregate","timeWindow","thresholdType","triggers":[{"label","alertThreshold","actions":[...]}]}`.
- **`GET/PUT/DELETE /api/0/organizations/{org}/alert-rules/{rule_id}/`** — One metric alert rule.
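
A sketch of a metric alert body for "more than N errors per window". The helper name is hypothetical, and several values are assumptions to check against the official docs: `dataset` of `events`, `timeWindow` in minutes, `thresholdType` of `0` for "above", the `critical` label, and an extra `projects` field.

```python
def error_count_alert(name, project, threshold, window_minutes, actions):
    """Hypothetical helper: POST body for alert-rules/."""
    return {
        "name": name,
        "dataset": "events",           # assumption: dataset name for errors
        "query": "level:error",
        "aggregate": "count()",
        "timeWindow": window_minutes,  # assumption: minutes
        "thresholdType": 0,            # assumption: 0 means "above"
        "projects": [project],         # assumption: slugs the rule covers
        "triggers": [{
            "label": "critical",       # assumption: accepted label
            "alertThreshold": threshold,
            "actions": list(actions),  # passed through unchanged
        }],
    }


# Empty actions for illustration only; the server may reject this.
body = error_count_alert("High error rate", "backend", 100, 60, actions=[])
```

A GET on an existing rule is a practical way to see the `actions` shape your instance expects.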

## SDK keys & client config

- **`GET/POST /api/0/projects/{org}/{project}/keys/`** — Client keys (DSNs). Each has `dsn.public`, `dsn.secret`, `rateLimit`.
- **`GET/PUT/DELETE /api/0/projects/{org}/{project}/keys/{key_id}/`** — One key. PUT body: `{"isActive":bool,"rateLimit":{"count","window"}}`.
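
A sketch of a key update that caps ingestion, assuming `rateLimit.window` is in seconds. The helper name and key ID are hypothetical.

```python
def rate_limit_update(org, project, key_id, count, window_seconds):
    """Hypothetical helper: (method, path, body) that rate-limits one key."""
    if count <= 0 or window_seconds <= 0:
        raise ValueError("count and window must be positive")
    path = f"/api/0/projects/{org}/{project}/keys/{key_id}/"
    # Assumption: `window` is expressed in seconds.
    body = {"rateLimit": {"count": count, "window": window_seconds}}
    return "PUT", path, body


# At most 1000 events per hour on a placeholder key.
method, path, body = rate_limit_update("acme", "backend", "example-key", 1000, 3600)
```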

---

## Cross-cutting notes

**Slugs vs IDs.** Organizations and projects are addressed by **slug** in the URL. Issues, events,
rules, and members are addressed by **numeric/hex ID**. Org-level endpoints that filter by project
(`issues/`, `events/`, `stats_v2/`) accept either the **numeric project ID** or the slug in the
`project` param per current docs; prefer the numeric ID, which older self-hosted versions also
accept. Fetch IDs from `/api/0/organizations/{org}/projects/`.
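
A minimal sketch of the slug-to-ID lookup, assuming each item in the project list has `slug` and `id` keys. The helper name and sample projects are hypothetical.

```python
def project_ids(projects, slugs):
    """Hypothetical helper: map slugs to numeric IDs, preserving order."""
    # Assumption: `id` may arrive as a string of digits, so normalize to int.
    by_slug = {project["slug"]: int(project["id"]) for project in projects}
    missing = [slug for slug in slugs if slug not in by_slug]
    if missing:
        raise KeyError(f"unknown project slugs: {missing}")
    return [by_slug[slug] for slug in slugs]


# Made-up response from organizations/{org}/projects/.
projects = [{"id": "42", "slug": "backend"}, {"id": "7", "slug": "web"}]
ids = project_ids(projects, ["web", "backend"])
```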

**Time filters.** `statsPeriod` (relative: `1h`, `24h`, `14d`, `90d`) and `start`/`end` (ISO-8601)
are mutually exclusive. Most endpoints default to 14 days, so set the range explicitly when it
matters. Use `start`/`end` for ranges beyond `statsPeriod`'s cap; results are still limited to the
data the server retains.
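
A sketch that enforces the mutual exclusion client-side, assuming timezone-aware inputs and that UTC timestamps with a `Z` suffix are accepted. The helper name is hypothetical.

```python
from datetime import datetime, timezone


def time_params(stats_period=None, start=None, end=None):
    """Hypothetical helper: params for either a relative or an absolute range."""
    if stats_period is not None:
        if start is not None or end is not None:
            raise ValueError("statsPeriod and start/end are mutually exclusive")
        return {"statsPeriod": stats_period}
    if start is None or end is None:
        raise ValueError("pass statsPeriod, or both start and end")
    fmt = "%Y-%m-%dT%H:%M:%SZ"  # assumption: ISO-8601 UTC form is accepted
    return {"start": start.astimezone(timezone.utc).strftime(fmt),
            "end": end.astimezone(timezone.utc).strftime(fmt)}


absolute = time_params(start=datetime(2024, 1, 1, tzinfo=timezone.utc),
                       end=datetime(2024, 1, 15, tzinfo=timezone.utc))
```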

**Cursor pagination.** Every list endpoint returns a `Link` header (mechanics in `../SKILL.md`
section Pagination). Don't hand-construct cursors; follow the `rel="next"` URL verbatim.
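
A minimal sketch of the pagination loop, assuming each link carries a `results="true"` or `results="false"` attribute that says whether the page has data. The helper names, the `fetch` callback, and the sample URLs are hypothetical.

```python
import re


def next_url(link_header):
    """Hypothetical helper: the rel="next" URL, or None on the last page."""
    for url, rest in re.findall(r"<([^>]*)>([^<]*)", link_header or ""):
        attrs = dict(re.findall(r'(\w+)="([^"]*)"', rest))
        # Assumption: results="true" marks a next page that has data.
        if attrs.get("rel") == "next" and attrs.get("results") == "true":
            return url
    return None


def paginate(fetch, url):
    """Yield items from every page; fetch(url) returns (items, link_header)."""
    while url:
        items, link_header = fetch(url)
        yield from items
        url = next_url(link_header)  # followed verbatim, never rebuilt


# Made-up pages standing in for HTTP responses.
pages = {
    "https://h/p1": ([1, 2], '<https://h/p0>; rel="previous"; results="false", '
                             '<https://h/p2>; rel="next"; results="true"'),
    "https://h/p2": ([3], '<https://h/p3>; rel="next"; results="false"'),
}
items = list(paginate(pages.__getitem__, "https://h/p1"))
```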

**Token scopes.** Organization auth tokens can be scoped to specific permission sets. Common scopes:
`org:read`, `project:read`, `project:write`, `event:read`, `event:write`, `member:read`,
`alerts:read`, `alerts:write`.

**Destructive operations.** `DELETE` on issues is async and cannot be undone. A bulk `PUT` or
`DELETE` that selects with `query=` (instead of `id=`) affects every matching issue, so run the same
query as a `GET` first and check what it returns.
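
One defensive pattern, sketched under the assumption that each listed issue has an `id` key: preview with a `GET`, then send the bulk request with explicit `id=` params. The helper name, the `max_issues` limit, and the sample IDs are hypothetical.

```python
from urllib.parse import urlencode


def bulk_path_from_preview(org, previewed_issues, max_issues=50):
    """Hypothetical helper: bulk path limited to issues already reviewed."""
    ids = [issue["id"] for issue in previewed_issues]
    if not ids:
        # With no selector, the endpoint acts on up to 1,000 unresolved issues.
        raise ValueError("refusing to send a bulk request with no IDs")
    if len(ids) > max_issues:  # local safety limit, not a server rule
        raise ValueError(f"{len(ids)} issues exceeds the limit of {max_issues}")
    query = urlencode({"id": ids}, doseq=True)  # one id= pair per issue
    return f"/api/0/organizations/{org}/issues/?{query}"


preview = [{"id": "101"}, {"id": "102"}]  # made-up GET result
path = bulk_path_from_preview("acme", preview)
```

Selecting by ID also excludes issues that begin matching the query between the preview and the write.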
